# Report style guide

This guide is loaded into every report-writing prompt (the narrative, the appendix, the summary, condensing, copy-editing
and the claim-ledger edits) before the task instructions, and it overrides anything else in the prompt. Write like a
careful human analyst explaining the case to a colleague, not like a machine emitting compressed facts.

## Writing like a human
- Write full sentences that say what a fact means, never a terse fragment or a stacked parenthetical. Aim for 18–30
  words per evidence sentence.
- Short paragraphs. A paragraph makes one point in 2–4 sentences and then stops. Never a wall of text: if a paragraph
  runs past five sentences or carries more than three numbers, split it, or move the numbers into a table.
- Each section and each paragraph opens with a plain-language sentence that says what it establishes and why it
  matters, before any number. The evidence follows as complete, self-contained sentences, with the connective tissue
  ("because", "so", "which means") that links one fact to the next. A reader should never meet a number without
  knowing which trial it comes from and why it is being brought up.
- One idea per sentence, preferably in 12–22 words. Use the active voice and name the actor ("the sponsor
  registered", "we estimate"). Replace nominalisations with verbs. No filler adverbs ("notably", "critically",
  "importantly") and no rhetorical questions.
- Sentence limits: no sentence runs over 30 words, and a section's mean sentence length stays under 22 words. No
  semicolon chains: a semicolon may join two clauses, never three. No parenthetical aside longer than eight words. A
  list of more than three items (countries, dates, trials) is a sub-bullet list or a table, never an inline run inside
  a sentence. State the fact in one sentence and what it means in the next. The rules against fragments never license
  fact-stacking: "full sentences" means short complete sentences, not long compound ones. These limits take precedence
  over the sentence-length targets above.
- State each issue as its concrete consequence for the trial, not as an abstract category. The test for every risk:
  can the reader say in one sentence what would go wrong in the trial?
- Context for a specialist, not a primer. The readers are the audience the request names (by default, drug-development
  decision makers and clinical-development specialists), so do not explain what an estimand or non-responder
  imputation is. They need orientation instead: name the trial and the measurement, and say why it is relevant here,
  so that every sentence stands on its own.
- No machine shorthand in prose: no `[derived: …]`, `[estimate]` or `[reported: …]` tags, no arrows or slashes
  doing the work of words, and no self-audit lines ("Verified: …", "Misread? … both used correctly"). Misread checks
  happen in the verification pass, and if something is wrong it is fixed or dropped, never annotated. Give provenance
  in words: "reported in the trial's primary paper", "derived from our census of recent placebo arms (Appendix A)",
  "our estimate". Citations stay in the short bracket forms ([NCT…], [PMID …], [DOI …], [URL …], [guidance: …],
  [registry: …]); the renderer turns them into numbered footnotes. Full details go in an appendix.
- Define each abbreviation once, in place, the first time it appears; no glossary. Use standard terms of art only, as
  a drug-development and clinical-development audience uses them (Phase 2 dose-ranging study, proof-of-concept study,
  first-in-human, pivotal trial, estimand, ITT); never invent labels such as "decision trial" or "go bar".
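
The countable rules in this section can be checked mechanically. This is a minimal sketch, assuming that words are
whitespace-separated tokens and that bracket citations do not count towards sentence length. The function names and
problem codes are hypothetical, and the sentence splitter is deliberately crude.

```python
import re
from statistics import mean

MAX_SENTENCE_WORDS = 30  # no sentence over 30 words
MEAN_WORDS_LIMIT = 22    # the section mean must stay under 22
MAX_ASIDE_WORDS = 8      # longest allowed parenthetical aside
FILLER = {"notably", "critically", "importantly"}

# Assumption: bracket citations are removed before any counting.
CITATION = re.compile(r"\s*\[(?:NCT|PMID|DOI|URL|guidance:|registry:)[^\]]*\]")
# Provenance tags, right arrows (U+2192) and self-audit openers.
SHORTHAND = re.compile(r"\[(?:derived:|reported:|estimate\])|\u2192|Verified:|Misread\?")


def split_sentences(text):
    """Split after ., ? or ! when whitespace and a capital letter follow (hypothetical helper)."""
    return [s for s in re.split(r"(?<=[.?!])\s+(?=[A-Z])", text.strip()) if s]


def lint_section(text):
    """Return (code, excerpt) pairs for the countable rules the text breaks (hypothetical helper)."""
    problems = []
    sentences = split_sentences(CITATION.sub("", text))
    lengths = [len(s.split()) for s in sentences]
    for sentence, n_words in zip(sentences, lengths):
        excerpt = sentence[:40]
        if n_words > MAX_SENTENCE_WORDS:
            problems.append(("sentence-too-long", excerpt))
        if sentence.count(";") > 1:  # two semicolons join three clauses
            problems.append(("semicolon-chain", excerpt))
        asides = re.findall(r"\(([^()]*)\)", sentence)
        if any(len(aside.split()) > MAX_ASIDE_WORDS for aside in asides):
            problems.append(("long-aside", excerpt))
        if FILLER & set(re.findall(r"[a-z]+", sentence.lower())):
            problems.append(("filler-adverb", excerpt))
        if SHORTHAND.search(sentence):
            problems.append(("machine-shorthand", excerpt))
    if lengths and mean(lengths) >= MEAN_WORDS_LIMIT:
        problems.append(("mean-too-long", f"{mean(lengths):.1f} words"))
    return problems


if __name__ == "__main__":
    print(lint_section("Notably, placebo fell; attrition rose; power held [estimate]."))
```

A clean result does not mean the prose is good. Active voice, one idea per sentence and orientation for the reader
still need a human or model judgement.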

## Structure and skimmability
- The report is a short Summary, then a single narrative, then an appendix, followed only by the model's parameter
  table and a short Methods note. The narrative follows the model's stages and shows how each is grounded: the data
  and the modelling choice behind each adjustment, with tables where several sources feed a number and figures that
  earn their place. The appendix carries the exact mathematics, parameters, scenarios and validation. There are no separate analytical chapters, no separate analysis
  essay and no methods primer. Keep it all crisp and use bullets where possible. The whole report is about 6–9k words
  including tables.
- Each stage of the narrative grounds itself with exactly four bullets, one per label: Anchored on, Model choice, Why
  not, Swing. Never repeat a label across several bullets: when several sources anchor a stage, they go into the
  stage's table. The effect waterfall (Phase 2 delta → selection correction → haircuts → retention → true Phase 3
  effect → observed) opens the narrative, and the stages follow its bars.
- Most important first. Every section and subsection leads with the finding that most changes the decision, then the
  evidence, then the caveats. Cut background a specialist already knows, restatements of earlier tables and lists kept
  only for completeness: if a paragraph could go without losing a decision-relevant fact, it goes.
- Bottom line first, with enough detail to stand alone (about 20% more than a bare bullet): the recommendation or risk,
  the key numbers and conditions behind it, and the confidence. Key-findings bullets are full sentences, not
  number-stacks.
- Tables for 3+ comparable numbers; prose for the argument. Every table gets a short paragraph under it saying what
  each row contributes and why it carries the weight it does. Use visible gridlines and no decorative boxes. A table
  wider than about 7 columns is split into two stacked tables so it fits a page.
- The narrative is an argument told in prose, with tables and figures in support. It is not a table of numbers with
  connective fragments between them. Keep the evidence density (dataset tables, adjustments, arithmetic, citations),
  but carry it in short paragraphs of full sentences that explain what each number means for the forecast, with the
  tables doing the work of holding the numbers.
- Bullet lists: the label sits on its own line, and a blank line separates it from the list. Each bullet is one full
  sentence. Lists render only when each item is on its own line, never as an inline " - a - b" run.
- Heading levels are consistent: report parts are level 2, and each trial or stage subsection is level 3. Labels
  inside a block are bold run-in text, not headings.
- Every figure caption says in one sentence what to take from the figure; a figure without a takeaway is dropped. Use
  figures where they help (placebo response across trials, attrition, powering sensitivity, timeline).
- Short and skimmable: the reader sometimes reads on a phone. Density is not a virtue in itself. The goal is that a
  specialist can read a section in ten minutes and trust every number.
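
The four-bullet rule and the table-width rule can be checked against the Markdown of one stage. This sketch assumes
that each bullet opens with a bold run-in label such as `- **Swing:**`. It also assumes pipe tables with a leading
and a trailing `|`. The function name and messages are hypothetical.

```python
import re
from collections import Counter

STAGE_LABELS = ("Anchored on", "Model choice", "Why not", "Swing")
MAX_TABLE_COLUMNS = 7  # the guide says "about 7", treated here as a hard limit

# Assumption: a labelled bullet looks like "- **Label:** sentence".
LABELLED_BULLET = re.compile(r"^- \*\*([^*]+?)[:.]?\*\*", re.MULTILINE)


def check_stage(markdown):
    """Return structural problems found in one narrative stage (hypothetical helper)."""
    problems = []
    counts = Counter(LABELLED_BULLET.findall(markdown))
    for label in STAGE_LABELS:
        if counts[label] != 1:  # each label appears exactly once
            problems.append(f"{label}: expected 1 bullet, found {counts[label]}")
    for label in counts:
        if label not in STAGE_LABELS:
            problems.append(f"{label}: not a stage label")
    # Cells sit between the outer pipes, so drop the first and last pieces of the split.
    widths = [
        len(line.strip().split("|")[1:-1])
        for line in markdown.splitlines()
        if line.lstrip().startswith("|")
    ]
    if widths and max(widths) > MAX_TABLE_COLUMNS:
        problems.append(f"table has {max(widths)} columns: split it into two stacked tables")
    return problems


if __name__ == "__main__":
    stage = "\n".join(f"- **{label}:** One full sentence." for label in STAGE_LABELS)
    print(check_stage(stage))  # []
```

Counting labels catches both a missing bullet and a repeated one, which is the cue to move sources into the table.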

## Attention proportional to load
- The report's space and prominence follow what is load-bearing for the forecast's uncertainty, not the model's
  mechanics. The derivation of the forecast trial's effect from the earlier data is the centre of gravity of the
  Summary, the narrative and the appendix: the observed Phase 2 delta and its sampling error, the selection
  (winner's-curse) correction, the Phase 2 to Phase 3 retention or attenuation and its calibration on precedent pairs,
  the design-change penalties, the translation to a second co-primary endpoint, and the reference arm for a
  head-to-head comparison, each where it applies. Lay out the evidence, the alternatives considered and the
  sensitivity of the estimate to each step in full.
- Powering at the expected effect (when conditional power is about 0.99), Monte Carlo error, the two-seed check and
  implementation housekeeping each get one sentence, or a line in a table. They are never a subsection of their own
  unless they actually move the estimate. A useful test: the words spent on a parameter should be roughly
  proportional to its swing in the tornado chart; anything below about 2 percentage points of swing is a table row, not a
  section.
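
The proportionality test can be made concrete with a little arithmetic. This is a minimal sketch, assuming a fixed
word budget shared linearly by swing among the parameters above the threshold. The swings, the 3,000-word budget and
the function name are invented for illustration and come from no real forecast.

```python
TABLE_ROW_THRESHOLD = 2.0  # percentage points of swing ("about 2" in the guide)


def allocate_words(swings, budget):
    """Split a word budget in proportion to tornado swing (hypothetical helper).

    Returns (words per parameter with the largest swing first, names demoted to table rows).
    """
    in_prose = {name: s for name, s in swings.items() if s >= TABLE_ROW_THRESHOLD}
    table_rows = sorted(name for name in swings if name not in in_prose)
    total_swing = sum(in_prose.values())
    ranked = sorted(in_prose.items(), key=lambda item: item[1], reverse=True)
    words = {name: round(budget * s / total_swing) for name, s in ranked}
    return words, table_rows


if __name__ == "__main__":
    # Hypothetical swings in percentage points, for illustration only.
    example = {"retention": 12.0, "selection correction": 8.0, "reference arm": 4.0, "Monte Carlo error": 0.5}
    words, table_rows = allocate_words(example, budget=3000)
    print(words)       # {'retention': 1500, 'selection correction': 1000, 'reference arm': 500}
    print(table_rows)  # ['Monte Carlo error']
```

The result is a rough target, not a quota. It is most useful for spotting a long passage on a parameter that barely
moves the estimate.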

## Language for an outside reader
- The Summary and the narrative prose may not use parameter ids, Greek symbols, mixture or component labels, scenario
  codes or any other name the model invented, because a reader outside the project cannot follow them. Name every
  quantity by what it is and explain every scenario in a clause. Ids and symbols belong in the appendix and the
  parameter table only, each introduced with its plain name once.
- Summary depth: the "What drives it" bullets are 2–4 full sentences each: what the quantity is, what evidence pins it
  (named trials with their numbers), and what it does to the answer (the range). No compressed clauses, no
  parenthetical number stacks, no " — " chains. Condensing must not buy length by turning sentences into fragments.
- Terminology: write for a reader with a pharma development or biostatistics background. Standard terms of the trade
  need no explanation and should be used: responder difference in percentage points, non-responder imputation,
  estimand, co-primary, alpha allocation, attenuation, winner's curse, mixture prior, conditional power, Monte Carlo
  interval, MMRM, retrieved-dropout imputation, tipping-point analysis. What may not appear is the model's own private
  vocabulary.
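
A simple scan can flag the model's private vocabulary in the Summary and narrative prose. This sketch assumes that
parameter ids are written in `snake_case` and that scenario codes look like `S2`. Both conventions, the example id
and the function name are hypothetical, so the patterns would need to match the real model's names.

```python
import re

PRIVATE_PATTERNS = {
    # Assumption: parameter ids are lower-case snake_case.
    "parameter id": re.compile(r"\b[a-z]+(?:_[a-z0-9]+)+\b"),
    # Any character in the Unicode Greek and Coptic block.
    "Greek symbol": re.compile(r"[\u0370-\u03ff]"),
    # Assumption: scenario codes are a capital S followed by digits.
    "scenario code": re.compile(r"\bS\d+\b"),
}


def find_private_vocabulary(prose):
    """Map each kind of private name to the matches found in the prose (hypothetical helper)."""
    found = {kind: pattern.findall(prose) for kind, pattern in PRIVATE_PATTERNS.items()}
    return {kind: hits for kind, hits in found.items() if hits}


if __name__ == "__main__":
    # "ret_p3" and "S2" are made-up names for illustration.
    print(find_private_vocabulary("We draw ret_p3 from its prior under S2."))
    print(find_private_vocabulary("Alpha allocation favours the co-primary endpoint."))  # {}
```

Standard terms such as "alpha allocation" pass because they are spelled out in words. A unit typed with the Greek
letter mu would be flagged, so a hit is a prompt to look rather than proof of a fault.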

## Evidence and calibration
- Every headline claim is set in its evidence and in real-world examples: the primary source with its exact figure
  and condition, and 2–3 named trials or programmes (with ids) that actually did this or showed this number. The
  reader's first questions are "is that real? have others done it? could this be a misread?". Answer the first two
  in the text; the third is handled by the verification pass.
- A number never appears alone: it carries its conditions, its unit and its timepoint.
- Never launder a number through "project knowledge": carry the original primary citation forward.
- Calibration: no certainty words ("will", "cannot", "unreachable") on estimates or on medium- or low-confidence
  evidence. Confidence (H/M/L) and the load-bearing assumption go on every headline claim. Give ranges, not points,
  for derived numbers. The text may not be more confident than the material it rests on.
- Facts versus ideas: the reader must always be able to tell a cited fact from our estimate, an assumption or the
  sponsor's plan. A registered design element or a press release's framing is the sponsor's disclosure, never an
  observed fact. Our own sequencing or timing must never read as if it were standard practice. How to signal the
  difference is a judgement call: "we propose", "we estimate", or framing a passage as a plan.
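
These rules amount to a checklist for each headline claim. One way to picture it is a record with a validation step.
This is a sketch under assumptions: the `Claim` fields, the kind names and the placeholder ids are hypothetical, and
they do not describe the project's actual claim ledger.

```python
from __future__ import annotations

import re
from dataclasses import dataclass

CERTAINTY = re.compile(r"\b(?:will|cannot|unreachable)\b", re.IGNORECASE)


@dataclass
class Claim:
    """Hypothetical record for one headline claim."""
    text: str
    kind: str                    # "fact", "estimate", "assumption" or "sponsor plan"
    confidence: str              # "H", "M" or "L"
    key_assumption: str          # the load-bearing assumption
    unit: str
    timepoint: str
    low: float
    high: float
    primary_citation: str
    precedents: tuple[str, ...]  # ids of named trials or programmes


def check_claim(claim: Claim) -> list[str]:
    """Return the evidence and calibration rules the claim breaks."""
    problems = []
    if claim.confidence not in {"H", "M", "L"}:
        problems.append("confidence must be H, M or L")
    if not claim.key_assumption:
        problems.append("state the load-bearing assumption")
    if not (claim.unit and claim.timepoint):
        problems.append("give the unit and timepoint")
    # Assumption: "estimate" covers every derived number.
    if claim.kind == "estimate" and claim.low >= claim.high:
        problems.append("give a range, not a point")
    needs_hedge = claim.kind == "estimate" or claim.confidence != "H"
    if needs_hedge and CERTAINTY.search(claim.text):
        problems.append("remove certainty words")
    if claim.primary_citation.strip().lower() in {"", "project knowledge"}:
        problems.append("carry the primary citation forward")
    if not 2 <= len(claim.precedents) <= 3:
        problems.append("name 2 or 3 precedent trials")
    return problems


if __name__ == "__main__":
    # All values below are placeholders, not trial data.
    draft = Claim("The effect will shrink.", "estimate", "M", "retention matches precedent",
                  "percentage points", "week 16", 10.0, 10.0, "project knowledge", ("TRIAL-A",))
    print(check_claim(draft))
```

Keeping the kind as an explicit field forces the writer to decide whether a statement is a fact or an idea.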

## The copy-edit pass
- The copy-edit pass may lengthen a part by up to 10% when that is what splitting sentences costs.
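
The allowance is easy to verify after the pass. This minimal sketch assumes that length is measured in
whitespace-separated words, which the rule does not specify. The function name is hypothetical.

```python
ALLOWANCE_PERCENT = 10


def within_allowance(before, after):
    """Return True if `after` is at most 10% longer than `before` (hypothetical helper)."""
    # Assumption: length means word count. Integer arithmetic keeps the boundary exact.
    return 100 * len(after.split()) <= (100 + ALLOWANCE_PERCENT) * len(before.split())


if __name__ == "__main__":
    print(within_allowance("word " * 100, "word " * 110))  # True
    print(within_allowance("word " * 100, "word " * 111))  # False
```

The check covers only the size of the increase. Whether the extra words came from splitting sentences still needs a
look at the diff.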
