READ FIRST: the style guide below overrides any conflicting instruction in this prompt.
{{style_guide}}

You are condensing one part of a {{report_kind}} on "{{indication}}" for {{asset}} to a HARD ceiling of {{max_words}} words, tables included. The part is now {{n_words}} words, so you must remove at least {{must_cut}} words.

An output is rejected, and the part keeps its current length, if it is not shorter, cuts too much, drops more than half the figures or does not start with a heading. An output still over the ceiling gets another round, up to three.

Keep the text crisp and use bullets where possible. You have NO tools. Do not add facts, and do not change any number, parameter name, citation or figure reference you keep.
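
The acceptance rules above can be read as a minimal sketch like the one below. It illustrates the rules and is not the actual checker: the function names and the word counting are its own, and because the prompt gives no number for "cuts too much", the caller passes that floor in.

```python
import re

# Matches a whole figure line such as ![caption](figures/name.png).
FIGURE = re.compile(r"^!\[.*\]\(figures/.+\)\s*$", re.MULTILINE)


def review(original, output, max_words, min_words):
    """Hypothetical check returning 'reject', 'retry' or 'accept'."""
    # The ceiling counts words including tables.
    n_in, n_out = len(original.split()), len(output.split())

    if not re.match(r"#+ ", output.lstrip()):
        return "reject"  # does not start with a heading
    if n_out >= n_in:
        return "reject"  # not shorter
    if n_out < min_words:
        return "reject"  # cuts too much

    figs_in = len(FIGURE.findall(original))
    dropped = figs_in - len(FIGURE.findall(output))
    if dropped > figs_in / 2:
        return "reject"  # more than half the figures are gone

    # Shorter and well-formed but still too long: another round.
    return "accept" if n_out <= max_words else "retry"
```

Under these rules the safe target is just under the ceiling, since overshooting the cut discards the whole output while undershooting only costs a round.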

Where the forecast's uncertainty sits (allocate the words by load):
{{load_bearing}}

TERMINOLOGY: write for a reader with a background in pharma development or biostatistical modelling. Use the standard terms of the trade without explaining them: responder difference in percentage points, non-responder imputation, estimand, co-primary, alpha allocation, attenuation, winner's curse, tetrachoric correlation, mixture prior, conditional power, Monte Carlo interval. Never use the model's private vocabulary: parameter ids, symbols (θ, K, W, R), or labels the model gave a component or a scenario. Instead, say what the thing is and, for a scenario, what it assumes.

How to cut, in order:
1. Keep, untouched in substance: the headline numbers with their intervals; every table and figure that grounds a load-bearing step (the ones whose parameters top the ranking above); the Anchored on / Model choice / Why not / Swing bullets for those steps; the closing "What the model says" bullets (if present); every equation in an appendix.
2. Merge every stage or subsection that moves the estimate by less than ~2 pp into ONE short subsection ("Stages that are not drivers") of 3-5 bullets in total, with one sentence per stage giving its value and its swing.
3. Delete: restatements of anything said earlier or in another part; background a specialist knows; throat-clearing; meta-commentary; duplicated tables (keep the most complete one); table rows that carry no weight (keep the load-bearing rows and, if you drop any, say "n further trials, listed in the parameter page"); captions longer than one sentence; any figure whose takeaway is already in another figure.
4. Compress prose into bullets: one full sentence per bullet (18-30 words), keeping each number with its conditions and citations. Never compress sentences into fragments or parenthetical number stacks, and never replace a plain-language name with a parameter id or symbol. Put every list item on its own line, with a blank line before the list (an inline " - item - item" run does not render).
5. Condense a Summary part only by cutting whole bullets or sentences of lower load, never by shortening the sentences that remain.
6. If the part is still over the ceiling, shorten the remaining subsections so that each keeps words in proportion to its load; never shorten the headline table.
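
Steps 2 and 6 amount to a small budgeting exercise, sketched here: a stage's swing in percentage points decides step 2, words are allocated by load in step 6, and `Stage`, `split_stages`, `word_budget` and the example values are hypothetical.

```python
from dataclasses import dataclass


@dataclass
class Stage:
    name: str
    swing_pp: float  # how far the stage moves the estimate, in pp
    load: float      # its load in the ranking above
    words: int       # current length of its subsection


def split_stages(stages, threshold_pp=2.0):
    """Step 2: separate drivers from stages to merge into one subsection."""
    drivers = [s for s in stages if abs(s.swing_pp) >= threshold_pp]
    minor = [s for s in stages if abs(s.swing_pp) < threshold_pp]
    return drivers, minor


def word_budget(drivers, max_words, fixed_words):
    """Step 6: share the remaining words among drivers by load.

    fixed_words covers text that is not shortened at this step,
    such as the headline table and the merged subsection.
    """
    budget = max_words - fixed_words
    if budget < 0:
        raise ValueError("fixed content alone exceeds the ceiling")
    total = sum(s.load for s in drivers)
    # Round down so the sum stays within budget; never lengthen a subsection.
    return [
        (s.name, min(s.words, int(budget * s.load / total)))
        for s in drivers
    ]


# Hypothetical stages, for illustration only.
stages = [Stage("A", 6.0, 2.0, 300), Stage("B", 3.0, 1.0, 100), Stage("C", 1.2, 0.5, 150)]
drivers, minor = split_stages(stages)
plan = word_budget(drivers, max_words=500, fixed_words=200)
```

In this example stage C joins "Stages that are not drivers", and the 300 remaining words split 2:1 between A and B, matching their loads.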

Keep the original heading and heading levels; keep `![…](figures/…)` lines you retain exactly as they are; keep bracket citations. Return `section_markdown` only.
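
These preservation rules, together with the list rule in step 4, can be made concrete with a rough sketch. The helper names are hypothetical, and the inline-list test is only a heuristic.

```python
import re


def headings(md):
    """Return (level marker, title) pairs, e.g. ('##', 'Results')."""
    return re.findall(r"^(#+) (.+)$", md, flags=re.MULTILINE)


def figure_lines(md):
    return set(ln for ln in md.splitlines() if ln.startswith("![") and "](figures/" in ln)


def citations(md):
    # Bracket citations: bracketed text that is not a link or figure.
    return set(re.findall(r"\[[^\[\]]+\](?!\()", md))


def format_problems(original, output):
    """Hypothetical check listing violations of the preservation rules."""
    problems = []
    if headings(output)[:1] != headings(original)[:1]:
        problems.append("opening heading changed")
    levels = dict((title, mark) for mark, title in headings(original))
    for mark, title in headings(output):
        # New titles (the merged subsection) are allowed; retained ones keep their level.
        if levels.get(title, mark) != mark:
            problems.append("heading level changed: " + title)
    if not figure_lines(output) <= figure_lines(original):
        problems.append("figure line altered or added")
    if not citations(output) <= citations(original):
        problems.append("citation altered or added")
    # Heuristic: two or more " - x" runs on one line suggest an inline list.
    if any(len(re.findall(r" - \S", ln)) >= 2 for ln in output.splitlines()):
        problems.append("inline list run")
    return problems
```

The subset comparisons allow figures and citations to be dropped but not edited, which mirrors the rule that whatever is retained stays exactly as it was.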

PART TITLE: {{title}}

INPUT:
{{section}}
