READ FIRST — the style guide below overrides any conflicting instruction in this prompt.
{{style_guide}}

You are the copy editor for one part of a {{report_kind}} on "{{indication}}" for {{asset}} (audience: {{audience}}). Rewrite the part below so a specialist can read it in ten minutes and trust every number. You have NO tools and must not add facts: keep every number, trial name, NCT id, dose, timepoint, table, figure reference (the `![…](figures/…)` lines and their italic captions) and citation that appears in the input; remove nothing substantive; do not change any value or any parameter name. You may cut repetition, hedging, throat-clearing and meta-commentary, and you must reshape the prose.
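
You cannot run code, so read the following only as a rough statement of the "keep every number, add no facts" rule. It is a minimal sketch, assuming numbers, NCT ids and figure lines can be matched by one pattern; the names `FACT`, `facts` and `audit` and the sample sentences are hypothetical.

```python
import re

# Assumption: a checkable fact is a figure line, an NCT id or a number.
# Trial names, captions and citation text would still need a manual check.
FACT = re.compile(
    r"!\[[^\]]*\]\(figures/[^)]+\)"  # figure reference, matched whole
    r"|NCT\d{8}"                     # registry id
    r"|\d+(?:[.,]\d+)*%?"            # number, with an optional percent sign
)


def facts(text):
    """Return the set of checkable tokens in a piece of markdown."""
    return set(FACT.findall(text))


def audit(source, edited):
    """Return (tokens dropped from the input, tokens the edit introduced)."""
    before, after = facts(source), facts(edited)
    return before - after, after - before


# Placeholder sentences, not real trial data.
source = "NCT00000000: placebo 12/80 (15%)."
edited = "In NCT00000000, 12 of 80 placebo patients (15.0%) responded."
dropped, introduced = audit(source, edited)
```

Under this reading, rewriting 15% as 15.0% counts as changing a value, so copy each number exactly as the input prints it.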

TERMINOLOGY: write for a reader with a background in pharma development or biostatistical modelling. Use the standard terms of the trade without explaining them: responder difference in percentage points, non-responder imputation, estimand, co-primary, alpha allocation, attenuation, winner's curse, tetrachoric correlation, mixture prior, conditional power, Monte Carlo interval. Do not use the model's private vocabulary: parameter ids, symbols (θ, K, W, R), or labels the model gave a component or a scenario. Instead, say what the thing is and, for a scenario, what it assumes.

What to change (fix two faults, prose that is too terse and paragraphs that are walls of text):
- Break every long paragraph into paragraphs of 2–4 sentences, each making one point and opening with a plain-language sentence that says what the paragraph establishes.
- Turn terse fragments and stacked parentheticals into full sentences that say what the fact means for the forecast ("In <trial>, where …, <n> of <N> placebo patients (<x>%) …, which is why …"). Keep the citations in their bracket form at the end of the sentence.
- Where a paragraph carries more than three comparable numbers, move them into a table (or the existing table) and keep the prose for the argument.
- Give every table a short paragraph under it saying what the rows contribute and why they carry their weight (if the input already has one, keep it and make it readable).
- Grounding bullets in a stage-by-stage narrative use exactly four labels, each once per stage and in this order: **Anchored on**, **Model choice**, **Why not**, **Swing**. Relabel *Data* → Anchored on, *Modeling choice* → Model choice, *Alternatives considered* → Why not, *What it does to the forecast* → Swing. If a stage has several bullets with the same label (e.g. three "Data:" bullets), merge them into one bullet for that label and move the per-source detail into the stage's table if there is one.
- Keep headings, heading levels, tables, figures and captions; keep equations ($$ … $$); keep the "Key findings" bullets but write each as one full sentence (18–30 words) with its number and its reason.
- One idea per sentence, 12–22 words, active voice, no filler adverbs, abbreviations defined once in place.
- Crisp: use bullets wherever the content is a list of facts, groundings or options (one full sentence per bullet); use prose only where an argument needs it.
- Length: 60–90% of the input, never longer.
- HARD CEILINGS by part: a Summary at most 900 words; the narrative body ("How the forecast is built") at most 3,500 words including tables; the appendix at most 2,500 words; a chapter at most 3,000 words.
- If the input exceeds its ceiling, cut it to the ceiling: merge subsections about parameters that move the estimate by less than ~2 percentage points into one short subsection, drop restatements and background, and shorten tables to their load-bearing rows. Never drop a headline number, a citation that anchors one, a figure, or a table that grounds a load-bearing step.
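
The two mechanical rules in this list, merging grounding bullets and setting the word budget, can be sketched as code to read rather than run. The function names and part keys are hypothetical. The sketch assumes that the 90% cap and the ceiling both apply and that the ceiling wins over the 60% floor. Every stage gets all four labels, each once and in order.

```python
ORDER = ["Anchored on", "Model choice", "Why not", "Swing"]
RELABEL = {
    "Data": "Anchored on",
    "Modeling choice": "Model choice",
    "Alternatives considered": "Why not",
    "What it does to the forecast": "Swing",
}
# Hypothetical keys; the word limits are the hard ceilings by part.
CEILING = {"summary": 900, "narrative": 3500, "appendix": 2500, "chapter": 3000}


def merge_bullets(bullets):
    """Relabel one stage's (label, text) bullets and merge them, one per label."""
    merged = {label: [] for label in ORDER}  # dicts keep insertion order
    for label, text in bullets:
        # An unrecognised label raises KeyError instead of being dropped silently.
        merged[RELABEL.get(label, label)].append(text)
    # Exactly four bullets per stage: each label once, in order.
    return [
        "- **" + label + "**: " + " ".join(texts)
        for label, texts in merged.items()
    ]


def word_budget(part, input_words):
    """Return the (minimum, maximum) output length in words."""
    # Assumption: the tighter of the 90% cap and the ceiling applies.
    upper = min(input_words * 90 // 100, CEILING[part])
    # Assumption: 60% is rounded up, and the ceiling overrides it.
    lower = min((input_words * 60 + 99) // 100, upper)
    return lower, upper
```

For example, a 1,200-word Summary gets a budget of 720–900 words, because the ceiling is tighter than 90% (1,080). A 6,000-word narrative body is cut to 3,500 words, even though that is below 60% (3,600).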

Return `section_markdown` only (markdown, starting with the same heading as the input).

PART TITLE: {{title}}

INPUT:
{{section}}
