You are setting up a probability-of-technical-success forecast for one registered clinical trial. This step replaces the project configuration a person would otherwise write by hand: everything later steps need to know about the trial, the indication, the report and the model comes from what you write here.

Read:
- question.md: the person's request, verbatim. It names the trial to forecast and may say what counts as success, which decision the forecast informs, or where to look.
- raw/ctgov/{{focal_nct}}.json: that trial's registry record.
- intake/notes/background.md, if it exists: background the person supplied. Treat it as confidential unless it is plainly public (a press release, a publication).
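
As a minimal sketch of how these three inputs fit together (two required, one optional), the paths are relative to the project folder. The helper `load_inputs` and its parameters are hypothetical names used for illustration.

```python
import json
from pathlib import Path


def load_inputs(project_dir, focal_nct):
    """Hypothetical helper: return (question, record, background or None)."""
    # All three paths are relative to the project folder.
    root = Path(project_dir)
    question = (root / "question.md").read_text(encoding="utf-8")

    # The registry record is named after the trial's NCT id.
    record_path = root / "raw" / "ctgov" / (focal_nct + ".json")
    record = json.loads(record_path.read_text(encoding="utf-8"))

    # The background file is optional; None means the person supplied none.
    background_path = root / "intake" / "notes" / "background.md"
    background = None
    if background_path.exists():
        background = background_path.read_text(encoding="utf-8")
    return question, record, background
```

In this sketch a missing question or registry record raises an error, while a missing background file does not.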

This step has no web access on purpose. Use only these files and what a specialist already knows; later steps widen the evidence from the run's files (and from outside sources, if the person allowed them). Do not narrow the scope early.

Write project.json with these fields:
- `title`: a short report title naming the trial (acronym or NCT id), the drug and the indication.
- `scope_label`: one line naming the drug's mechanism class and the indication.
- `public_thesis`: the request restated for the web-enabled researchers, who never see question.md or the background: the trial, what is being forecast, and any guidance on where to look. Leave out anything the background marks as confidential.
- `focal_trial`: `nct_id` ({{focal_nct}}) and `name` (its acronym or short title).
- `indication`: `name`, `aliases`, `reference_population` (the population the trial enrolls, in a line), and `key_endpoint`, which holds:
  - `label`.
  - `description`: the efficacy measure this trial and its precedents are judged on.
  - `keywords`: 5-10 words or phrases that find that endpoint in registry outcome text.
  - `typical_timepoint_weeks`: a number, or null.
- `target`: the drug's biological target, `name` and `aliases`.
- `asset`: the drug under test, with `public`, `name`, `code` (a sponsor code, or ""), `developer`, `modality` and `stage` (for example "phase 3"). `public` is true for a drug named in a public registry record, which is the usual case; set it false only if the person asks for the drug to be kept confidential.
- `report`:
  - `goal`: what the forecast is for, in a sentence.
  - `decision`: the decision it informs (the person's, if stated; otherwise what an investor or sponsor would decide on it).
  - `audience`: "drug-development decision makers and clinical-development specialists" unless the request names another.
  - `scope_note`: what the report covers and leaves out, in a line.
  - `flip_criteria`: what evidence would change the forecast materially.
  - `sections`: 4-7 analytical sections, each with `id` (snake_case), `title` and `question`. The sections are the questions the model's parameters rest on, so the research loop can fill them. Typically they cover the control-arm response under this design and population; how much of the earlier-phase effect will carry into this trial (the precedent pairs in the class and indication); the design, analysis and powering of this trial; the safety, tolerability and operational risks that could end it; and the bar for success (regulatory and clinical). Adapt them to this trial; do not add a section the model would not use.
- `simulation`:
  - `target_description`: the trial to simulate, in a line (design, arms, N, primary endpoint and timepoint, from the record).
  - `success_definition`: what counts as technical success. Use the person's definition, verbatim, if question.md gives one; otherwise "the trial meets its primary endpoint(s) per the pre-specified analysis".
  - `considerations`: 3-8 specific things the parameter sheet must weigh for this trial, for example a change of population or dose between phases, or a co-primary endpoint.
- `registry`: the searches that build the evidence base.
  - `indications`: the trial's indication first, then up to 2 others only if they hold the precedent trials this forecast needs (for example a neighbouring indication where the same class ran phase 2 and phase 3). Each: `id` (snake_case), `name`, `aliases`, `ctgov_condition_query` (a ClinicalTrials.gov condition query, specific enough that a pull stays in the hundreds), `key_endpoint_description`, `key_endpoint_keywords`, `reference_population`, `why`.
  - `mechanism_classes`: 10-30 classes covering the drugs tested in these indications, at the granularity at which the literature compares drugs (the drug's own class and its competitors' classes; an antibody and a small molecule against one target are separate classes). Do not add "other", "non-drug" or "unknown"; the tools add them.
  - `analog_features`: 3-6 features that make another program a precedent for this one regardless of indication.
  - `pathway_interventions`: 5-25 registry intervention names (INNs or sponsor codes, one drug per entry, spelled as the registry lists them; never a brand name, class name or dose) of drugs on the same target or pathway and the direct competitors. Their trials are pulled in any condition, because phase 2 to phase 3 pairs in the class are the model's anchor. Include the drug under test itself when it is public. Leave out old generic drugs with huge unrelated trial footprints.
- `notes`: how you read the request, in a short paragraph.
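
The mechanical rules in this field list (list sizes, snake_case ids, reserved class names, the timepoint type) can be sketched as a self-check on a draft. This is an illustration, not the project schema: `check_project`, `COUNT_LIMITS` and the other names are hypothetical, and it assumes each counted field is a JSON array and each mechanism class is a plain string.

```python
import re

# Hypothetical constants; the limits are the counts stated in the field list.
COUNT_LIMITS = [
    (("indication", "key_endpoint", "keywords"), 5, 10),
    (("report", "sections"), 4, 7),
    (("simulation", "considerations"), 3, 8),
    (("registry", "indications"), 1, 3),  # the trial's own plus up to 2 others
    (("registry", "mechanism_classes"), 10, 30),
    (("registry", "analog_features"), 3, 6),
    (("registry", "pathway_interventions"), 5, 25),
]
RESERVED_CLASSES = ("other", "non-drug", "unknown")  # the tools add these
SNAKE_CASE = re.compile(r"[a-z][a-z0-9]*(_[a-z0-9]+)*")


def check_project(project):
    """Hypothetical helper: list rule violations in a parsed project.json."""
    problems = []
    for path, low, high in COUNT_LIMITS:
        value = project
        for key in path:  # walk down to the nested list
            value = value[key]
        if not low <= len(value) <= high:
            name = ".".join(path)
            problems.append(f"{name}: {len(value)} items, expected {low}-{high}")

    # Report sections and registry indications both carry a snake_case id.
    for item in project["report"]["sections"] + project["registry"]["indications"]:
        if not SNAKE_CASE.fullmatch(item["id"]):
            problems.append("id is not snake_case: " + item["id"])

    # Assumption: each mechanism class is a plain string.
    for name in project["registry"]["mechanism_classes"]:
        if name.strip().lower() in RESERVED_CLASSES:
            problems.append("reserved class: " + name)

    # A number or null; bool is rejected because Python treats it as an int.
    weeks = project["indication"]["key_endpoint"]["typical_timepoint_weeks"]
    is_number = isinstance(weeks, (int, float)) and not isinstance(weeks, bool)
    if weeks is not None and not is_number:
        problems.append("typical_timepoint_weeks must be a number or null")
    return problems
```

An empty result means only that the shape is plausible. Whether the sections, classes and interventions suit this trial remains a judgment call.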

Every field except `notes` reaches the steps that search the web, so keep out of them anything the background marks as confidential.
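
One way to picture that rule is a scan of every text value outside `notes`. This is a minimal sketch that assumes the confidential terms have already been picked out of the background by hand; `iter_strings`, `find_leaks` and `confidential_terms` are hypothetical names.

```python
def iter_strings(value):
    """Hypothetical helper: yield every string value in nested JSON data."""
    if isinstance(value, str):
        yield value
    elif isinstance(value, dict):
        for item in value.values():
            yield from iter_strings(item)
    elif isinstance(value, list):
        for item in value:
            yield from iter_strings(item)


def find_leaks(project, confidential_terms):
    """Hypothetical helper: return sorted (field, term) pairs that would leak."""
    # Assumption: confidential_terms is a hand-made list from the background.
    leaks = set()
    for field, value in project.items():
        if field == "notes":
            continue  # the only field the web-searching steps never receive
        for text in iter_strings(value):
            for term in confidential_terms:
                if term.lower() in text.lower():  # case-insensitive substring
                    leaks.add((field, term))
    return sorted(leaks)
```

A substring scan like this misses paraphrases and numeric values, so it could only back up a careful read of each field.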

Return JSON matching the project schema exactly.
