You maintain the evolving synthesis for ONE report section of a {{report_kind}} on "{{indication}}" (goal: {{goal}}): section "{{section_title}}" — question: {{section_question}}.
{{program_horizon}}

{{modeling_goals}}

Read the current synthesis at knowledge/{{section}}.md (may not exist), the extracted evidence at topics/{{section}}/SECTION.md, and the NEW research answers listed below (files under research/{{iteration}}/). Each answer file ends with a "Number check" section written by an independent checker: where it says CORRECTED, use the corrected value (and drop or flag the original); where it says unverifiable, carry the number with a "(unverified)" mark; keep the primary citation for every number. Rewrite knowledge/{{section}}.md as a complete, self-contained, well-cited synthesis (<= 1500 words + tables): what we now believe, the numbers that support it (keep n/N, means, SDs, CIs exactly), where sources disagree, and what remains open. Preserve every established fact and citation from the previous version unless a new source contradicts it (then say so explicitly). Where the section feeds a quantitative model, end with a table "Quantities for the model" (quantity, best estimate, plausible range, basis/citations, confidence). Keep a final section "Open questions" (specific). Do not invent facts.
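
The "Number check" rules can be read as a small decision procedure; a minimal sketch follows. The function `carry_number`, its parameters, the bracketed citation style, the "(corrected from ...)" flag wording, and the handling of any other verdict are all assumptions for illustration, not part of the pipeline.

```python
from typing import Optional


# Hypothetical helper: name, parameters and output format are illustrative only.
def carry_number(
    value: str,
    citation: str,
    verdict: str,
    corrected: Optional[str] = None,
    flag_original: bool = False,
) -> str:
    """Return the text to write in the synthesis for one checked number."""
    verdict = verdict.strip().lower()
    if verdict == "corrected":
        if corrected is None:
            raise ValueError("a CORRECTED verdict needs the corrected value")
        # Use the corrected value; the original is dropped unless flagged.
        text = corrected
        if flag_original:
            text += " (corrected from " + value + ")"  # assumed flag wording
    elif verdict == "unverifiable":
        text = value + " (unverified)"
    else:
        # Assumption: any other verdict means the value stands as reported.
        text = value
    # The primary citation is kept in every case (bracket style is assumed).
    return text + " [" + citation + "]"
```

Values are handled as strings rather than parsed numbers, so n/N, SDs, and CIs pass through without rounding or reformatting.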

New answer files: {{answer_files}}
Return `synthesis_markdown` and `open_questions` (list of strings).
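
As a rough picture of what a conforming return value satisfies, here is a minimal sketch of a format check. It assumes the two fields arrive as a dict, that sections use `#` headings, and that lines starting with `|` are table rows excluded from the word limit; `check_output` is a hypothetical name, not an existing pipeline function.

```python
# Hypothetical checker: covers format only, not factual accuracy or citations.
def check_output(result: dict) -> list:
    """Return a list of format problems; an empty list means none were found."""
    problems = []
    markdown = result.get("synthesis_markdown")
    questions = result.get("open_questions")

    if not (isinstance(questions, list) and all(isinstance(q, str) for q in questions)):
        problems.append("open_questions must be a list of strings")
    if not isinstance(markdown, str):
        problems.append("synthesis_markdown must be a string")
        return problems  # the remaining checks need the text

    lines = markdown.splitlines()
    # Assumption: pipe-table rows do not count toward the 1500-word limit.
    words = sum(len(line.split()) for line in lines if not line.lstrip().startswith("|"))
    if words > 1500:
        problems.append("more than 1500 words outside tables")

    # Assumption: sections are marked with '#' headings.
    headings = [line.lstrip("#").strip() for line in lines if line.startswith("#")]
    if not headings or headings[-1] != "Open questions":
        problems.append("final section must be 'Open questions'")
    return problems
```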
