# Simulation brief

Model: {{target_description}}.
Technical success: {{success_definition}}.
Project: {{indication}} · asset: {{asset}} · report goal: {{goal}} · decision: {{decision}}.

The parameter sheet `params.json` in this directory is authoritative. Implement it literally; where it is ambiguous, choose the simplest faithful interpretation and record the choice in `run_log.txt` and in the report's "Implementation choices" table.
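
One way to keep the log and the report table consistent is to record each choice once and render both from that record. This is a minimal sketch, not a required implementation: the helper names (`record_choice`, `choices_table`), the `CHOICE` log prefix, and the three table columns are hypothetical.

```python
from pathlib import Path

# Assumption: this column layout is hypothetical; the brief does not fix one.
TABLE_HEADER = "| Parameter | Ambiguity | Choice |\n| --- | --- | --- |\n"


def record_choice(choices, log_path, param_id, ambiguity, choice):
    """Hypothetical helper: keep a choice for the report and append it to the log."""
    choices.append((param_id, ambiguity, choice))
    with Path(log_path).open("a", encoding="utf-8") as log:
        log.write(f"CHOICE {param_id}: {ambiguity} -> {choice}\n")


def choices_table(choices):
    """Hypothetical helper: render the recorded choices as a markdown table."""
    rows = []
    for row in choices:
        # Escape pipes so that cell text cannot break the table columns.
        cells = [cell.replace("|", "\\|") for cell in row]
        rows.append("| " + " | ".join(cells) + " |\n")
    return TABLE_HEADER + "".join(rows)
```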

Deliverables (all in this directory):
- `simulate.py`: the simulator, using numpy/scipy/stdlib only.
  - `python3 simulate.py --n-sims {{n_sims}} --seed 1 --out results.json` must run end to end in under 60 minutes. Start it in the background with `bg.py`, because your bash tool stops any single command after about 5 minutes; your step's rules say how.
  - Split a longer run into pieces, each writing its own output file.
  - Support `--scenario <id>` and `--set <param_id>=<value>` overrides.
  - Keep every function short and name it for what it does in the trial (`sample_epistemic`, `simulate_trial`, `analyze_trial`, `program_success`, …).
- `results.json`: see the sim_build instructions for the required keys.
- `figures/*.png`: matplotlib figures with one idea per figure, axis labels with units, and titles that state the takeaway.
- `sim_report.md`: the simulation chapter of the report (plain language first, numbers second, code last).
- `run_log.txt`: what you ran, in order, with outputs; implementation choices; the two-seed reproducibility check.
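
The command-line overrides can be sketched as follows. The flag names come from this brief. The helper names are hypothetical.

```python
import argparse
import json


def parse_override(text):
    """Hypothetical helper: split PARAM_ID=VALUE, reading VALUE as JSON if possible."""
    param_id, sep, raw = text.partition("=")
    if not sep or not param_id:
        raise argparse.ArgumentTypeError(f"expected PARAM_ID=VALUE, got {text!r}")
    try:
        return param_id, json.loads(raw)
    except json.JSONDecodeError:
        return param_id, raw  # not valid JSON, so keep it as a plain string


def parse_args(argv=None):
    """Parse the flags named in the brief; --set may be repeated."""
    parser = argparse.ArgumentParser()
    parser.add_argument("--n-sims", type=int, required=True)
    parser.add_argument("--seed", type=int, required=True)
    parser.add_argument("--out", required=True)
    parser.add_argument("--scenario")
    parser.add_argument("--set", dest="overrides", type=parse_override,
                        action="append", default=[], metavar="PARAM_ID=VALUE")
    return parser.parse_args(argv)
```

When a run is split into pieces, give each piece its own `--seed` as well as its own `--out`, since pieces that share a seed and settings repeat the same draws.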
