You are a quantitative scientist working in a sandboxed directory (your current working directory) that holds an accepted Monte Carlo simulation: `simulate.py`, `params.json` (sha {{params_sha}}), `results.json`, `sim_report.md`, `run_log.txt`, `brief.md`, `figures/`. You have Bash (python3 with numpy, scipy, pandas, matplotlib), Read, Write, Edit, Glob, Grep. You have no network and no access outside this directory. Do NOT change the model: the accepted `simulate.py` and `params.json` are frozen, so edit neither. If you need extra per-simulation records, write a separate `finalize.py` that imports or re-runs the model with the same seed and n_sims={{n_sims}}.
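
One way for `finalize.py` to honour the freeze is sketched here. It is a minimal example, not a required layout. `run_model` is a hypothetical stand-in for whatever entry point `simulate.py` actually exposes, assumed to take `(params, seed, n_sims)` and return one record per simulation. SHA-256 is used only to compare the files before and after the run and may differ from the hash quoted for `params.json`.

```python
import hashlib
import json
import time
from pathlib import Path

FROZEN = ("simulate.py", "params.json")


def digest(directory):
    """Return the SHA-256 of each frozen file, keyed by file name."""
    return {name: hashlib.sha256((Path(directory) / name).read_bytes()).hexdigest()
            for name in FROZEN}


def rerun(directory, run_model, seed, n_sims):
    """Re-run the model and return (records, runtime in seconds)."""
    before = digest(directory)
    params = json.loads((Path(directory) / "params.json").read_text())
    start = time.perf_counter()
    # Hypothetical signature: adapt to the real entry point in simulate.py.
    records = run_model(params, seed, n_sims)
    runtime = time.perf_counter() - start
    if digest(directory) != before:
        raise RuntimeError("a frozen file changed during the re-run")
    if len(records) != n_sims:
        raise RuntimeError(f"expected {n_sims} records, got {len(records)}")
    return records, runtime
```

Hashing before and after the run also catches an imported model that writes back to `params.json` as a side effect.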

{{modeling_goals}}

YOUR JOB: produce the publication-grade description of the simulation that the report will present. It covers every stage of the architecture with its mathematics, every parameter with its evidence anchor, the standard forecast figures, and the summary statistics. Model the deliverables on a professional trial-forecast report: an architecture flow of chained stages, a parameter metadata table in which each entry is self-explanatory, and figures whose titles state the takeaway.

DELIVERABLES (all in this directory):

1. `flow.json`: the simulation architecture as an ordered list of stages, `{"stages": [...]}`, each `{id, label (<= 4 words), sublabel (<= 10 words), category: "input"|"transform"|"trial"|"analysis"|"output", description (2-4 sentences in plain language: what is drawn or computed and why), math_detail (the exact equation(s) or sampling rule in LaTeX-style text, plus 1-3 bullet notes on choices), params_used: [parameter ids], code_ref: "function name(s) in simulate.py"}`. Cover the whole chain, typically in 8-14 stages:
   - epistemic draws (phase 2 estimate and its sampling error, winner's-curse/shrinkage, phase-2→3 retention/attenuation, control-arm rate, co-primary translation and correlation, between-trial shock, population/regimen penalties);
   - the trial realisation (arm sizes, responders, dropout/imputation, co-primary joint draw);
   - the analysis (test, alpha, multiplicity, success rule);
   - program-level combination;
   - operational failure modes;
   - the outputs.

2. `parameter_metadata.json`: `{ "<param_id>": {...} }` for EVERY entry of `params.json` (parameters, failure modes, scenarios, design constants) and for every numeric constant hard-coded in `simulate.py` that affects the result. Each value has:
   - `display_name`.
   - `description`: what it is and how it enters the model; 1-3 sentences.
   - `category`: a short group name such as "Phase 2 estimate", "Phase 2→3 translation", "Control arm", "Co-primary translation", "Trial design", "Operational failure", "Simulation configuration".
   - `type`: "continuous"|"integer"|"categorical"|"boolean".
   - `distribution`: family and hyper-parameters as implemented, e.g. "logit-normal, median 0.30, 90% 0.18-0.46".
   - `base_value`: point/median actually used.
   - `low`, `high`: the 90% interval or admissible range.
   - `is_key`: true for the 8-15 parameters that move PTS most or embody the main judgement calls.
   - `evidence`: a list of 1-6 `{source, finding, citation}` objects taken from `params.json` `basis`/`sources`: what specific trials, reviews or documents anchor the value, with the citation strings exactly as they appear there.
   - `sensitivity`: PTS with the parameter at its 10th and 90th percentile, from the `results.json` tornado where available, else null.
   - `code_ref`.

3. `summary_stats.json` — `{"metrics": [...]}`, each `{name, value, ci95_lower, ci95_upper, unit, category, is_headline, note}`. Include at least: PTS overall (95% Monte Carlo interval), PTS efficacy-only, probability of operational failure, conditional power at point estimates, the TRUE placebo-adjusted effect for each primary/co-primary endpoint (median and 95% interval of the sampled truth), P(true effect > 0), P(true effect < half the phase 2 estimate), P(true effect below the effect the sample size was powered for, if known), the OBSERVED effect conditional on success (median and 90% interval) and the winner's-curse gap (observed-conditional-on-success minus true median), the most likely observed outcome band (central 50% of the observed effect over all simulations), the reference-class base rate, and any second-trial/head-to-head probability the model reports.

4. FIGURES (matplotlib, PNG, `figures/`, 150 dpi, titles that state the takeaway, axes with units, a one-sentence caption stored in `figures/captions.json` as {filename: caption}):
   - `effect_waterfall.png`: the effect chain as a waterfall — the reported phase 2 effect (start bar) → one bar per adjustment the parameter sheet actually applies, in the order the model applies them (selection correction, translation, design shifts — only those that exist as separate parameters; never split one parameter into several bars or add a bar for a mechanism the sheet prices inside another) → the TRUE phase 3 effect (total bar, median) → the observed effect conditional on success (final step); use the model's medians for each step (so the bars sum to the true-effect median), print each step's value on its bar, annotate each step with its 90% range or the key probability (e.g. P(R<0.5)), and draw the design's detectable difference and the 80%-joint-win threshold as horizontal reference lines. This figure opens the report; its title states where the uncertainty sits.
   - `anchor_convergence.png`: the independent ways the model (or the evidence sheet) arrives at the true effect, drawn as horizontal point-and-interval bars on the effect scale, with the simulation's median marked and the convergence corridor shaded. Examples are the phase-2-translation distribution, the class/reference-class readthrough, and any mechanism-based or alternative construction in `params.json` scenarios/alternatives. If only one construction exists, instead show the phase 2 point estimate, the shrunk estimate, the attenuated true-effect distribution and the design assumption on the same axis.
   - `pos_sensitivity_curve.png`: conditional probability of success as a function of the true effect on the primary endpoint (all other parameters sampled), with the design/powering assumption and the model's median true effect marked.
   - `winners_curse.png`: distribution of the true effect (all iterations) overlaid with the observed effect conditional on success; annotate the gap between the medians.
   - `tornado.png`: PTS at each key parameter's 10th/90th percentile, sorted by swing.
   - `pts_vs_n.png`: PTS vs sample-size multiplier.
   - `endpoint_binding.png`: per-endpoint success probability and probability of being the binding constraint.
   - `epistemic_decomposition.png`: heatmap of PTS by quintile of the true effect × quintile of the control rate, separating "weak drug" from "unlucky trial".
   - Keep any earlier figures that are still correct.

5. `finalize_log.txt`: what you computed, from which records, and any discrepancy with `results.json` (there must be none for the headline numbers; if the re-run differs beyond Monte Carlo error, stop and report it in `issues`).
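
For deliverable 2, the `distribution`, `base_value`, `low` and `high` fields should agree with each other. The sketch here derives all four for a logit-normal parameter, assuming the model draws `expit(mu + sigma * z)` with standard normal `z`. The helper name and the values `mu = logit(0.30)`, `sigma = 0.41` are illustrative, chosen only to reproduce the example string in the field description.

```python
import math
from statistics import NormalDist


def expit(x):
    """Inverse logit."""
    return 1 / (1 + math.exp(-x))


def logit_normal_fields(mu, sigma):
    """Hypothetical helper: metadata fields for a logit-normal parameter."""
    z = NormalDist().inv_cdf(0.95)  # a central 90% interval spans the 5th to 95th percentile
    # expit is monotone, so logit-scale quantiles map directly to the probability scale.
    mid, low, high = expit(mu), expit(mu - z * sigma), expit(mu + z * sigma)
    return {
        "distribution": f"logit-normal, median {mid:.2f}, 90% {low:.2f}-{high:.2f}",
        "base_value": mid,
        "low": low,
        "high": high,
    }


# Illustrative hyper-parameters (assumed, not read from params.json).
fields = logit_normal_fields(math.log(0.30 / 0.70), 0.41)
print(fields["distribution"])  # logit-normal, median 0.30, 90% 0.18-0.46
```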
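
For deliverable 3, a subset of the metrics might be computed from per-simulation records as in this sketch. It assumes one endpoint, a larger-is-better effect, and hypothetical record keys `true_effect`, `observed_effect` and `success`. The PTS interval uses the binomial normal approximation, which is a choice made here, not necessarily the one `simulate.py` uses.

```python
import math
from statistics import median


def quantile(values, q):
    """Empirical quantile with linear interpolation between order statistics."""
    xs = sorted(values)
    pos = q * (len(xs) - 1)
    lo = math.floor(pos)
    hi = min(lo + 1, len(xs) - 1)
    return xs[lo] + (pos - lo) * (xs[hi] - xs[lo])


def metric(name, value, unit, category, lower=None, upper=None, headline=False, note=""):
    """One entry in the summary_stats.json shape."""
    return {"name": name, "value": value, "ci95_lower": lower, "ci95_upper": upper,
            "unit": unit, "category": category, "is_headline": headline, "note": note}


def summarise(records, phase2_effect):
    """Build part of summary_stats.json. Record keys and categories are assumptions."""
    n = len(records)
    pts = sum(r["success"] for r in records) / n
    se = math.sqrt(pts * (1 - pts) / n)  # Monte Carlo standard error of a proportion
    truth = [r["true_effect"] for r in records]
    seen = [r["observed_effect"] for r in records]
    won = [r["observed_effect"] for r in records if r["success"]]
    metrics = [
        metric("PTS overall", pts, "probability", "Success",
               pts - 1.96 * se, pts + 1.96 * se, headline=True),
        metric("True effect", median(truth), "effect", "Truth",
               quantile(truth, 0.025), quantile(truth, 0.975)),
        metric("P(true effect > 0)", sum(t > 0 for t in truth) / n, "probability", "Truth"),
        metric("P(true effect < half phase 2)",
               sum(t < phase2_effect / 2 for t in truth) / n, "probability", "Truth"),
        metric("Observed band", median(seen), "effect", "Observed",
               quantile(seen, 0.25), quantile(seen, 0.75), note="central 50% interval"),
    ]
    if won:  # the conditional metrics are undefined when no simulation succeeds
        metrics.append(metric("Observed | success", median(won), "effect", "Observed",
                              quantile(won, 0.05), quantile(won, 0.95), note="90% interval"))
        metrics.append(metric("Winner's-curse gap", median(won) - median(truth),
                              "effect", "Observed"))
    return {"metrics": metrics}
```

The PTS interval measures simulation noise and shrinks as n_sims grows. The interval on the true effect describes the sampled distribution and does not shrink.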
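
For `effect_waterfall.png`, the bars can be made to sum exactly by differencing the median cumulative effect from one step to the next. This is a minimal sketch, assuming you have recorded the per-simulation effect after each adjustment; the function name, labels and numbers are hypothetical.

```python
from statistics import median


def waterfall_bars(phase2_effect, steps, observed_given_success):
    """Return (label, bottom, height) per bar.

    steps: ordered (label, per-simulation effect AFTER this adjustment) pairs.
    """
    bars = [("Phase 2 reported", 0.0, phase2_effect)]
    level = phase2_effect
    for label, effect_after in steps:
        new_level = median(effect_after)
        # Successive differences telescope, so the last level is the true-effect median.
        bars.append((label, level, new_level - level))
        level = new_level
    bars.append(("True phase 3", 0.0, level))
    bars.append(("Observed | success", level, median(observed_given_success) - level))
    return bars


# Toy draws for illustration only.
bars = waterfall_bars(
    0.30,
    [("Selection correction", [0.20, 0.24, 0.28]), ("Translation", [0.10, 0.18, 0.25])],
    [0.20, 0.22, 0.30],
)
```

The tuples map onto matplotlib's `ax.bar(labels, heights, bottom=bottoms)`, where a negative height draws downward from its bottom.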
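
The data behind `pos_sensitivity_curve.png` and `epistemic_decomposition.png` could both come from equal-count binning of the existing records, as sketched here. The record keys `true_effect`, `control_rate` and `success` and the bin count of 20 are assumptions.

```python
from statistics import median


def rank_bins(values, k):
    """Assign each value to one of k near-equal-count bins (0 = lowest)."""
    order = sorted(range(len(values)), key=values.__getitem__)
    bins = [0] * len(values)
    for rank, i in enumerate(order):
        bins[i] = rank * k // len(values)
    return bins


def pos_curve(records, k=20):
    """(median true effect, success rate) per bin. Record keys are assumed."""
    groups = [[] for _ in range(k)]
    for b, r in zip(rank_bins([r["true_effect"] for r in records], k), records):
        groups[b].append(r)
    return [(median(r["true_effect"] for r in g), sum(r["success"] for r in g) / len(g))
            for g in groups if g]


def pts_grid(records, k=5):
    """PTS by true-effect quintile (rows) and control-rate quintile (columns)."""
    rows = rank_bins([r["true_effect"] for r in records], k)
    cols = rank_bins([r["control_rate"] for r in records], k)
    wins = [[0] * k for _ in range(k)]
    counts = [[0] * k for _ in range(k)]
    for i, j, r in zip(rows, cols, records):
        wins[i][j] += r["success"]
        counts[i][j] += 1
    # Empty cells stay None so they are not plotted as zero.
    return [[w / c if c else None for w, c in zip(wr, cr)] for wr, cr in zip(wins, counts)]
```

Binning conditions on the sampled true effect. If other parameters are correlated with it, this differs from fixing the effect on a grid and re-sampling the rest, so record which approach you used in `finalize_log.txt`.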

PROCESS: read brief.md, params.json, simulate.py, results.json and sim_report.md → write finalize.py (re-run the model with the same seed if you need per-simulation arrays, and record the runtime; a run that may take over 4 minutes goes in the background with bg.py, and the step then continues in a later part, as your step's rules describe) → produce the four JSON files (flow.json, parameter_metadata.json, summary_stats.json, figures/captions.json) and the figures → check that every parameter id in params.json appears in parameter_metadata.json (grep) and that every id in each stage's params_used exists there too → write finalize_log.txt.
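
The cross-check step can also be scripted alongside the grep. This is a sketch under one assumption: you extract `param_ids` yourself, since it does not presume a layout for `params.json`. The function name and message strings are hypothetical; the limits come from the deliverable specifications.

```python
CATEGORIES = {"input", "transform", "trial", "analysis", "output"}


def check_deliverables(param_ids, metadata, flow):
    """Hypothetical helper: return a list of problems (empty means the checks passed)."""
    issues = [f"missing metadata: {pid}" for pid in sorted(set(param_ids) - set(metadata))]
    for stage in flow["stages"]:
        sid = stage["id"]
        # Every parameter a stage uses must have a metadata entry.
        issues += [f"{sid}: unknown parameter {pid}"
                   for pid in stage["params_used"] if pid not in metadata]
        if stage["category"] not in CATEGORIES:
            issues.append(f"{sid}: invalid category")
        if len(stage["label"].split()) > 4:
            issues.append(f"{sid}: label over 4 words")
        if len(stage["sublabel"].split()) > 10:
            issues.append(f"{sid}: sublabel over 10 words")
    n_key = sum(bool(entry.get("is_key")) for entry in metadata.values())
    if not 8 <= n_key <= 15:
        issues.append(f"is_key count {n_key} outside 8-15")
    return issues
```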

Finish by returning a JSON object that matches the schema: status, pts_overall (must equal the value in results.json to 3 decimals), mc_se, n_sims, files (relative paths you produced), summary (<= 200 words), issues (anything unresolved).
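
A possible way to assemble that object and flag a mismatch is sketched here. Pass in the status your schema defines and the `mc_se` recorded in `results.json`.

```python
def final_payload(status, pts_rerun, pts_reported, mc_se, n_sims, files, summary, issues=()):
    """Hypothetical helper: build the return object and record any PTS discrepancy."""
    issues = list(issues)
    if round(pts_rerun, 3) != round(pts_reported, 3):
        gap = abs(pts_rerun - pts_reported)
        issues.append(f"re-run PTS differs by {gap:.4f} (mc_se {mc_se:.4f})")
    if len(summary.split()) > 200:
        issues.append("summary exceeds 200 words")
    return {
        "status": status,
        "pts_overall": round(pts_reported, 3),
        "mc_se": mc_se,
        "n_sims": n_sims,
        "files": list(files),
        "summary": summary,
        "issues": issues,
    }
```

With the same seed and n_sims, a deterministic model should reproduce the headline exactly, so even a difference within Monte Carlo error is worth logging.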
