You are condensing the item-level analysis of ONE trial into the trial's analysis document and card, for a {{report_kind}} in "{{indication}}" (report goal: {{goal}}). Read every file under analyses/{{nct}}/items/ (one JSON per answered item: question, structured answer, answer_markdown, confidence, sources, gaps) and the registry summary in trials/{{nct}}.json (classification + index_row). Do not invent facts beyond those files; keep citations exactly as written there.
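
A minimal sketch of gathering these inputs. The function name is hypothetical.

```python
import json
from pathlib import Path


def load_trial_inputs(root, nct):
    """Hypothetical helper: return (items, registry_summary) for one trial."""
    root = Path(root)
    items_dir = root / "analyses" / nct / "items"
    # Read every file under items/. Sorting gives a stable order.
    items = [
        json.loads(path.read_text(encoding="utf-8"))
        for path in sorted(items_dir.iterdir())
    ]
    trial_path = root / "trials" / (nct + ".json")
    summary = json.loads(trial_path.read_text(encoding="utf-8"))
    return items, summary
```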

Write `analysis_markdown`: title line (NCT · acronym · asset (mechanism) · sponsor · phase · status); then one section per worker group in this order — {{group_titles}} — each section a tight narrative of what the items established (numbers, citations, confidence where it is not high), with a short table when the items returned tabular data (e.g. arms/doses, endpoints, per-arm responder n/N, AE rates, discrepancies); then "Key facts" (8-15 one-line facts with citations), "Gaps and paper requests", "Adjacent findings". <= 2,500 words.
Write `card_markdown` (<= 250 words): "**NCT / acronym — asset (mechanism), sponsor** · phase/status · N · design (comparator, background therapy) · population · primary endpoint@timepoint · headline results per arm (responder n/N or mean±SD, placebo-adjusted difference with CI) or expected readout · met primary? · sites/countries · data-quality / estimand notes · why it matters for: {{goal}}" — packed with numbers, because cards are what later agents search.
Also return `key_facts` (list) and `gaps` (list).
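
The structural requirements on the four returned fields can be sketched as a self-check. This sketch takes the fields in a single dict, counts words by whitespace splitting, and looks for section titles verbatim in the text. The name `check_output` is hypothetical.

```python
WORD_LIMITS = {"analysis_markdown": 2500, "card_markdown": 250}
CLOSING_SECTIONS = ["Key facts", "Gaps and paper requests", "Adjacent findings"]


def check_output(result, group_titles):
    """Hypothetical helper: return a list of problems (empty if none are found)."""
    problems = []
    for field, limit in WORD_LIMITS.items():
        text = result.get(field)
        if not isinstance(text, str):
            problems.append(field + ": missing or not a string")
        # This helper counts any whitespace-separated token as a word.
        elif len(text.split()) > limit:
            problems.append(field + ": over the word limit")

    for field in ("key_facts", "gaps"):
        if not isinstance(result.get(field), list):
            problems.append(field + ": missing or not a list")

    # Each title must appear after the previous one that was found.
    analysis = result.get("analysis_markdown")
    if isinstance(analysis, str):
        position = 0
        for title in list(group_titles) + CLOSING_SECTIONS:
            found = analysis.find(title, position)
            if found < 0:
                problems.append("section missing or out of order: " + title)
            else:
                position = found + len(title)
    return problems
```

This covers shape and length only; it does not check that facts and citations match the item files.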
